<!-- Copyright 2026 Anthropic PBC -->
<!-- SPDX-License-Identifier: Apache-2.0 -->

# The Research Desk: SEC agents workshop

Workshop sample code. Not maintained and not accepting contributions.

A hands-on workshop for [Claude Managed Agents](https://www.anthropic.com/engineering/managed-agents): build an equity research desk that reads SEC filings with [`edgartools`](https://github.com/dgunning/edgartools), behind a self-hosted web console. You chat with a **head of research**, which staffs the desk by dispatching one **filing analyst per ticker** through a **custom tool**. The app's own server fulfils that tool, so as long as the server stays up, the fan-out keeps running with your laptop lid closed. Each analyst delegates to **sub-agent specialists**, is graded by an **outcome rubric**, and writes what it learned into a shared **memory store** that persists across runs. A scheduled deployment turns the desk's work into a standing weekly memo.

The point of the exercise is the fan-out/fan-in shape of long-running agent systems (many sessions, one durable body of knowledge), orchestrated by a long-lived server that holds the credential. The app is Next.js + TypeScript; the only Python in the system is `edgartools`, which runs inside the agents' sandbox.
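
That shape fits in a few lines. This is a minimal sketch, not the code in `src/lib/analysis.ts`: `fanOut`, `TickerResult`, and the `analyze` callback (a stand-in for "run one analyst session to completion") are hypothetical names, and the worker pool is just one way to bound concurrency.

```typescript
// Hypothetical result type: one entry per ticker, success or failure.
type TickerResult<R> =
  | { ticker: string; ok: true; value: R }
  | { ticker: string; ok: false; error: string };

// Hypothetical helper: runs `analyze` once per ticker, at most `limit` at a time.
async function fanOut<R>(
  tickers: string[],
  limit: number,
  analyze: (ticker: string) => Promise<R>, // assumed stand-in for an analyst session
): Promise<TickerResult<R>[]> {
  const results = new Array<TickerResult<R>>(tickers.length);
  let next = 0;

  // Each worker claims the next unclaimed index until none remain.
  async function worker(): Promise<void> {
    while (next < tickers.length) {
      const i = next++;
      const ticker = tickers[i];
      try {
        results[i] = { ticker, ok: true, value: await analyze(ticker) };
      } catch (err) {
        // Record the failure so one bad ticker does not abort the sweep.
        results[i] = { ticker, ok: false, error: String(err) };
      }
    }
  }

  // Fan out to the workers, then fan in once all of them have drained the list.
  const size = Math.min(Math.max(1, limit), tickers.length);
  await Promise.all(Array.from({ length: size }, () => worker()));
  return results; // same order as `tickers`
}
```

Writing results by index keeps the output in watchlist order even though sessions finish at different times.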

**The full guided walkthrough is [WORKSHOP.md](WORKSHOP.md).** It's build-it-yourself: `main` leaves the chat round-trip (send a message, stream the reply), the agent definitions, the memory mount, the outcome kickoff, and the dispatch handler as numbered `TODO(workshop-N)` stubs, and the walkthrough's acts take you through filling them in. The finished versions of the stubbed files live in [`solutions/`](./solutions). Open this directory in Claude Code and the bundled `/workshop` skill acts as a coach (`/workshop act 1`, `/workshop next`), making or guiding each change and explaining it as it goes.

## What's in the box

| Piece | What it is |
|---|---|
| The web console (`src/`) | Desk chat, live dispatch progress, scorecards table + CSV, memory browser, deployments, setup |
| The orchestrator (`src/lib/orchestrator.ts`) | Watches the head session server-side and answers its `dispatch_analysts` tool calls by fanning out analyst sessions |
| `prompts/` | System prompts for the head, analyst, and specialists; the analysis task + rubric; the weekly memo task |
| `skills/edgartools/` | A custom Skill that teaches the agents the `edgartools` API, uploaded via the Skills API at provision time |
| `watchlists/semis.txt` | The default semiconductor watchlist |
| `desk.json`, `outputs/` (gitignored) | Provisioned resource IDs and downloaded scorecards, respectively |
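
The orchestrator's job can be sketched as a watch-and-answer loop: when the head's stream delivers `agent.custom_tool_use` for `dispatch_analysts`, the server runs the analysts and sends back a `user.custom_tool_result` matched by the tool-use event's id. `HeadEvent` and `HeadSession` are this example's own wrapper, not the contents of `src/lib/orchestrator.ts`.

```typescript
// The head's custom tool call, as this example's wrapper exposes it.
type HeadEvent = { type: "agent.custom_tool_use"; id: string; name: string; input: unknown };

// This example's wrapper around the head session.
interface HeadSession {
  // Yields the `agent.custom_tool_use` events from the head's stream.
  events(): AsyncIterable<HeadEvent>;
  // Sends a `user.custom_tool_result` matched by the tool-use event's id.
  sendToolResult(toolUseEventId: string, content: string): Promise<void>;
}

async function watchHead(
  head: HeadSession,
  dispatch: (input: unknown) => Promise<string>, // runs the fan-out
): Promise<void> {
  const answered = new Set<string>();
  for await (const event of head.events()) {
    if (event.name !== "dispatch_analysts") continue;
    // Skip a call this loop has already handled.
    if (answered.has(event.id)) continue;
    answered.add(event.id);

    let content: string;
    try {
      content = await dispatch(event.input);
    } catch (err) {
      // Report the failure as the tool result instead of leaving the call open.
      content = `dispatch failed: ${String(err)}`;
    }
    await head.sendToolResult(event.id, content);
  }
}
```

Replying even on failure matters because the head is waiting on that tool result before it can continue.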

## Quickstart

Requirements: Node.js 22+, an Anthropic API key with Managed Agents access.

```bash
npm install
cp .env.example .env.local        # set ANTHROPIC_API_KEY and EDGAR_IDENTITY
npm run dev                       # http://localhost:3100
```

Then in the app: **Setup → Provision the desk** (one time), **Scorecards → Analyze NVDA** to watch a single analyst closely, and **Desk** to talk to the head of research:

> Sweep NVDA, AMD and MU and rank them by margin durability. Where is inventory piling up?

The head reads the desk memory and dispatches analysts where it needs fresh work. The server fans them out (progress appears inline; every session links to the Console), and the ranked report comes back in the same conversation, which persists across visits.
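
The head is an agent, so "needs fresh work" is its own judgement call. As a rough mental model only, the sketch below follows the head's system prompt: the desk memory holds one note per company per filing under `/companies/<TICKER>/`, and the head uses the existing note if the desk already analyzed a company's latest filing, unless the user explicitly wants a fresh sweep; `MemoryNote`, `filing`, `latestFiling`, and `freshSweep` are the sketch's own names.

```typescript
// The sketch's own view of one memory-store note.
interface MemoryNote {
  path: string;
  filing: string;
}

// A ticker needs an analyst unless it has a note for its latest filing,
// or whenever the user explicitly wants a fresh sweep.
function tickersNeedingWork(
  tickers: string[],
  notes: MemoryNote[],
  latestFiling: Record<string, string>,
  freshSweep: boolean,
): string[] {
  if (freshSweep) return tickers;
  return tickers.filter((ticker) => {
    // The trailing slash stops "MU" from matching a longer ticker's directory.
    const prefix = `/companies/${ticker}/`;
    return !notes.some(
      (note) => note.path.startsWith(prefix) && note.filing === latestFiling[ticker],
    );
  });
}
```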

For a long-lived deployment, build the container: `docker build -t research-desk . && docker run --env-file .env -p 3100:3100 -v desk-data:/srv/research-desk/data research-desk`. This app is intentionally **not** aimed at serverless hosting: the orchestrator is a long-lived in-process watcher.
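
To see why an in-process watcher ties the app to one process, here is a minimal sketch that keeps at most one watcher per session in memory. `ensureWatcher`, the `__deskWatchers` global, and the `watch` callback are hypothetical, not the repo's implementation.

```typescript
type WatcherRegistry = Map<string, Promise<void>>;

// Hypothetical global slot, so the registry survives a module being re-evaluated.
const holder = globalThis as typeof globalThis & { __deskWatchers?: WatcherRegistry };

// Starts `watch` in the background unless this process is already watching the session.
// Returns true if a new watcher was started.
function ensureWatcher(
  sessionId: string,
  watch: (sessionId: string) => Promise<void>, // assumed long-running async loop
): boolean {
  const registry = (holder.__deskWatchers ??= new Map<string, Promise<void>>());
  if (registry.has(sessionId)) return false;

  const running = watch(sessionId)
    .catch((err) => console.error(`watcher ${sessionId} failed:`, err))
    .finally(() => {
      registry.delete(sessionId); // allow a restart once the loop has ended
    });
  registry.set(sessionId, running);
  return true;
}
```

Both the registry and the pending promise live in process memory, so a host that freezes or discards the process after a response would stop the watcher mid-dispatch.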

## How each platform feature is used

| Feature | Where |
|---|---|
| Sessions, fan-out | one analyst session per ticker, bounded concurrency, run by the server (`src/lib/analysis.ts`) |
| Custom tools + `requires_action` | the head's `dispatch_analysts` tool, fulfilled by the server-side orchestrator |
| Sub-agents (multiagent) | each analyst coordinates a financials extractor and a risk analyst |
| Outcomes | every analysis runs as `user.define_outcome` against `prompts/analyze_rubric.md` |
| Memory stores | `/companies/<TICKER>/…` notes + `/memos/…`, shared by every session, persistent across runs |
| Skills API | `skills/edgartools/SKILL.md`, uploaded at provision time and attached to the analyst agents |
| Environments | cloud container with `edgartools` preinstalled and networking limited to SEC + package hosts |
| Session outputs | each analyst writes `scorecard.json`; the server downloads, validates, and tabulates them |
| Deployments (research preview) | the weekly desk memo (Deployments tab) |
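
The "Session outputs" row (validate, then tabulate) can be sketched as follows. The fields `ticker`, `gross_margin_pct`, and `company_name` are three of the `scorecard.json` fields listed in `prompts/analyze_task.md`, and `parseScorecard` and `toCsv` are illustrative names.

```typescript
// A subset of the scorecard.json fields.
interface Scorecard {
  ticker: string;
  gross_margin_pct: number;
  company_name: string;
}

// Parses agent-written JSON and throws if a field is missing or mistyped.
function parseScorecard(raw: string): Scorecard {
  const data: unknown = JSON.parse(raw);
  if (typeof data !== "object" || data === null) throw new Error("not an object");
  const { ticker, gross_margin_pct, company_name } = data as Record<string, unknown>;
  if (typeof ticker !== "string" || ticker === "") throw new Error("invalid ticker");
  if (typeof gross_margin_pct !== "number" || !Number.isFinite(gross_margin_pct)) throw new Error("invalid gross_margin_pct");
  if (typeof company_name !== "string") throw new Error("invalid company_name");
  return { ticker, gross_margin_pct, company_name };
}

// RFC 4180 quoting: wrap fields with commas, quotes, or line breaks; double inner quotes.
function csvField(value: string): string {
  return /[",\r\n]/.test(value) ? `"${value.replace(/"/g, '""')}"` : value;
}

// One header row, then one row per scorecard, separated by CRLF.
function toCsv(cards: Scorecard[]): string {
  const rows = cards.map((c) =>
    [c.ticker, String(c.gross_margin_pct), c.company_name].map(csvField).join(","),
  );
  return ["ticker,gross_margin_pct,company_name", ...rows].join("\r\n");
}
```

Validating at download time keeps a malformed file from one analyst out of the shared table.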

## Credentials

The server resolves its credential from `ANTHROPIC_API_KEY`, `ANTHROPIC_AUTH_TOKEN` (`sk-ant-oat0…` bearer tokens), Workload Identity Federation environment variables, or an Anthropic CLI profile. The browser never handles a key. `EDGAR_IDENTITY` is not a secret; it's the contact string the SEC requires on automated requests, and it's baked into the agents' instructions at provision time.
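
A minimal sketch of that lookup, following the SDK's credential precedence when no credential is passed to the constructor: `ANTHROPIC_API_KEY` / `ANTHROPIC_AUTH_TOKEN`, then an explicit `ANTHROPIC_PROFILE`, then the federation environment variables, then the implicit active profile. `pickCredentialSource` is a hypothetical name, and the two boolean flags stand in for detection logic that is not shown.

```typescript
type CredentialSource = "api-key" | "auth-token" | "workload-identity" | "cli-profile";

// Hypothetical helper: reports which source to use, never the secret itself.
function pickCredentialSource(
  env: Record<string, string | undefined>,
  hasWorkloadIdentity: boolean, // federation variables were detected
  hasCliProfile: boolean, // an active CLI profile was found
): CredentialSource {
  // First match wins.
  if (env.ANTHROPIC_API_KEY) return "api-key";
  if (env.ANTHROPIC_AUTH_TOKEN) return "auth-token";
  if (env.ANTHROPIC_PROFILE) return "cli-profile";
  if (hasWorkloadIdentity) return "workload-identity";
  if (hasCliProfile) return "cli-profile";
  throw new Error("no Anthropic credential found");
}
```

Server code would pass `process.env` as `env`. Because the function returns only a label, its result is safe to show in the browser.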
